# Individual Contributor License Agreement ("Agreement") v2.2

Thank you for your interest in the claude-tag-plugins project (the "Project"), owned and managed by Anthropic, PBC (the "Company"). To clarify the intellectual property license granted with Contributions from any person or entity, the Company must have on file a signed Contributor License Agreement ("CLA") from each Contributor, indicating agreement with the license terms below. This Agreement is for your protection as a Contributor as well as the protection of the Company and its users. It does not change your rights to use your own Contributions for any other purpose.

You accept and agree to the following terms and conditions for Your Contributions (present and future) that you submit to the Company. In return, the Company shall not use Your Contributions in a way that is contrary to the public benefit or inconsistent with its bylaws in effect at the time of the Contribution. Except for the license granted herein to the Company and recipients of software distributed by the Company, You reserve all right, title, and interest in and to Your Contributions.

## 1. Definitions

"You" (or "Your") shall mean the copyright owner or legal entity authorized by the copyright owner that is making this Agreement with the Company. For legal entities, the entity making a Contribution and all other entities that control, are controlled by, or are under common control with that entity are considered to be a single Contributor. For the purposes of this definition, "control" means (i) the power, direct or indirect, to cause the direction or management of such entity, whether by contract or otherwise, or (ii) ownership of fifty percent (50%) or more of the outstanding shares, or (iii) beneficial ownership of such entity.

"Contribution" shall mean any original work of authorship, including any modifications or additions to an existing work, that is intentionally submitted by You to the Company for inclusion in, or documentation of, any of the products owned or managed by the Company (the "Work"). For the purposes of this definition, "submitted" means any form of electronic, verbal, or written communication sent to the Company or its representatives, including but not limited to communication on electronic mailing lists, source code control systems, and issue tracking systems that are managed by, or on behalf of, the Company for the purpose of discussing and improving the Work, but excluding communication that is conspicuously marked or otherwise designated in writing by You as "Not a Contribution."

## 2. Grant of Copyright License

Subject to the terms and conditions of this Agreement, You hereby grant to the Company and to recipients of software distributed by the Company a perpetual, worldwide, non-exclusive, no-charge, royalty-free, irrevocable copyright license to reproduce, prepare derivative works of, publicly display, publicly perform, sublicense, and distribute Your Contributions and such derivative works.

## 3. Grant of Patent License

Subject to the terms and conditions of this Agreement, You hereby grant to the Company and to recipients of software distributed by the Company a perpetual, worldwide, non-exclusive, no-charge, royalty-free, irrevocable (except as stated in this section) patent license to make, have made, use, offer to sell, sell, import, and otherwise transfer the Work, where such license applies only to those patent claims licensable by You that are necessarily infringed by Your Contribution(s) alone or by combination of Your Contribution(s) with the Work to which such Contribution(s) was submitted. If any entity institutes patent litigation against You or any other entity (including a cross-claim or counterclaim in a lawsuit) alleging that Your Contribution, or the Work to which You have contributed, constitutes direct or contributory patent infringement, then any patent licenses granted to that entity under this Agreement for that Contribution or Work shall terminate as of the date such litigation is filed.

## 4. Legal Entitlement

You represent that You are legally entitled to grant the above license. If Your employer(s) has rights to intellectual property that You create that includes Your Contributions, You represent that You have received permission to make Contributions on behalf of that employer, that Your employer has waived such rights for Your Contributions to the Company, or that Your employer has executed a separate Corporate CLA with the Company.

## 5. Original Creation

You represent that each of Your Contributions is Your original creation (see section 7 for submissions on behalf of others). You represent that Your Contribution submissions include complete details of any third-party license or other restriction (including, but not limited to, related patents and trademarks) of which you are personally aware and which are associated with any part of Your Contributions.

## 6. Support and Warranties

You are not expected to provide support for Your Contributions, except to the extent You desire to provide support. You may provide support for free, for a fee, or not at all. Unless required by applicable law or agreed to in writing, You provide Your Contributions on an "AS IS" BASIS, WITHOUT WARRANTIES OR CONDITIONS OF ANY KIND, either express or implied, including, without limitation, any warranties or conditions of TITLE, NON-INFRINGEMENT, MERCHANTABILITY, or FITNESS FOR A PARTICULAR PURPOSE.

## 7. Third-Party Work

Should You wish to submit work that is not Your original creation, You may submit it to the Company separately from any Contribution, identifying the complete details of its source and of any license or other restriction (including, but not limited to, related patents, trademarks, and license agreements) of which You are personally aware, and conspicuously marking the work as "Submitted on behalf of a third-party: [named here]".

## 8. Notification

You agree to notify the Company of any facts or circumstances of which You become aware that would make these representations inaccurate in any respect.
