# Contributor Covenant Code of Conduct

## Our Pledge

We as members, contributors, and leaders pledge to make participation in our
community a harassment-free experience for everyone, regardless of age, body
size, visible or invisible disability, ethnicity, sex characteristics, gender
identity and expression, level of experience, education, socio-economic status,
nationality, personal appearance, race, religion, or sexual identity
and orientation.

We pledge to act and interact in ways that contribute to an open, welcoming,
diverse, inclusive, and healthy community.

## Our Standards

Examples of behavior that contributes to a positive environment for our
community include:

- Demonstrating empathy and kindness toward other people
- Being respectful of differing opinions, viewpoints, and experiences
- Giving and gracefully accepting constructive feedback
- Accepting responsibility and apologizing to those affected by our mistakes,
  and learning from the experience
- Focusing on what is best not just for us as individuals, but for the
  overall community

Examples of unacceptable behavior include:

- The use of sexualized language or imagery, and sexual attention or
  advances of any kind
- Trolling, insulting or derogatory comments, and personal or political attacks
- Public or private harassment
- Publishing others' private information, such as a physical or email
  address, without their explicit permission
- Other conduct which could reasonably be considered inappropriate in a
  professional setting

## Enforcement Responsibilities

Community leaders are responsible for clarifying and enforcing our standards of
acceptable behavior and will take appropriate and fair corrective action in
response to any behavior that they deem inappropriate, threatening, offensive,
or harmful.

Community leaders have the right and responsibility to remove, edit, or reject
comments, commits, code, wiki edits, issues, and other contributions that are
not aligned to this Code of Conduct, and will communicate reasons for moderation
decisions when appropriate.

## Scope

This Code of Conduct applies within all community spaces, and also applies when
an individual is officially representing the community in public spaces.
Examples of representing our community include using an official email address,
posting via an official social media account, or acting as an appointed
representative at an online or offline event.

## Enforcement

Instances of abusive, harassing, or otherwise unacceptable behavior may be
reported to the community leaders responsible for enforcement at
**opensource@anthropic.com**. All complaints will be reviewed and investigated
promptly and fairly.

All community leaders are obligated to respect the privacy and security of the
reporter of any incident.

## Enforcement Guidelines

Community leaders will follow these Community Impact Guidelines in determining
the consequences for any action they deem in violation of this Code of Conduct:

### 1. Correction

**Community Impact**: Use of inappropriate language or other behavior deemed
unprofessional or unwelcome in the community.

**Consequence**: A private, written warning from community leaders, providing
clarity around the nature of the violation and an explanation of why the
behavior was inappropriate. A public apology may be requested.

### 2. Warning

**Community Impact**: A violation through a single incident or series
of actions.

**Consequence**: A warning with consequences for continued behavior. No
interaction with the people involved, including unsolicited interaction with
those enforcing the Code of Conduct, for a specified period of time. This
includes avoiding interactions in community spaces as well as external channels
like social media. Violating these terms may lead to a temporary or
permanent ban.

### 3. Temporary Ban

**Community Impact**: A serious violation of community standards, including
sustained inappropriate behavior.

**Consequence**: A temporary ban from any sort of interaction or public
communication with the community for a specified period of time. No public or
private interaction with the people involved, including unsolicited interaction
with those enforcing the Code of Conduct, is allowed during this period.
Violating these terms may lead to a permanent ban.

### 4. Permanent Ban

**Community Impact**: Demonstrating a pattern of violation of community
standards, including sustained inappropriate behavior, harassment of an
individual, or aggression toward or disparagement of classes of individuals.

**Consequence**: A permanent ban from any sort of public interaction within
the community.

## Attribution

This Code of Conduct is adapted from the [Contributor Covenant][homepage],
version 2.0, available at
<https://www.contributor-covenant.org/version/2/0/code_of_conduct.html>.

Community Impact Guidelines were inspired by
[Mozilla's code of conduct enforcement ladder](https://github.com/mozilla/diversity).

[homepage]: https://www.contributor-covenant.org

For answers to common questions about this Code of Conduct, see the FAQ at
<https://www.contributor-covenant.org/faq>.
