# Contributing to claude-tag-plugins

## Contributor License Agreement

Before we can merge your pull request, you must sign Anthropic's
[Contributor License Agreement](./CLA.md). The CLA bot will comment on your PR with
instructions the first time you open one.

## Setting up the environment

The only runtime dependencies are `curl` and `jq` (for the bundled scripts). No package
manager setup is needed. Clone the repo and you're ready:

```sh
git clone https://github.com/anthropics/claude-tag-plugins.git
cd claude-tag-plugins
```
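
To confirm both dependencies are on your `PATH`, a quick check along these lines should do.
This is a minimal sketch; `check_deps` is a hypothetical helper, not part of the repo.

```sh
# Hypothetical helper: report every command that is missing, return 1 if any are.
check_deps() {
  rc=0
  for cmd in "$@"; do
    # `command -v` succeeds only if the shell can resolve the name.
    command -v "$cmd" >/dev/null 2>&1 || { echo "missing: $cmd" >&2; rc=1; }
  done
  return "$rc"
}

if check_deps curl jq; then
  echo "dependencies found"
fi
```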

To test a script against a real service, export the relevant environment variables and run
the script directly:

```sh
export GLEAN_BASE_URL="https://your-company-be.glean.com"
export GLEAN_API_TOKEN="your-token"
enterprise-search/skills/enterprise-search/scripts/es_search.sh "test query"
```

## Plugin structure

Each plugin lives under `<service>/` and must follow this layout exactly:

```
<service>/
├── .claude-plugin/plugin.json        # Manifest (name, description, version)
└── skills/<service>-api/
    ├── SKILL.md                      # Connection guide and core operations
    ├── references/                   # Full endpoint catalogs, read on demand
    └── scripts/                      # Executable helpers (where present)
```
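
The layout can be checked mechanically before review. This is a minimal sketch, assuming
you run it from the repo root, that the manifest keys are literally `name`, `description`,
and `version`, and that only the manifest and `SKILL.md` are strictly required.
`check_layout` is a hypothetical helper, not part of the repo.

```sh
# Hypothetical helper. Usage: check_layout <service> [skill-dir]
check_layout() {
  manifest="$1/.claude-plugin/plugin.json"
  skill="$1/skills/${2:-$1-api}/SKILL.md"   # skill directory defaults to <service>-api

  # Assumption: these two files are required; references/ and scripts/ are optional.
  for path in "$manifest" "$skill"; do
    [ -f "$path" ] || { echo "missing: $path" >&2; return 1; }
  done

  # Assumption: key names match the layout comment. -e makes jq fail on a false result.
  jq -e '.name and .description and .version' "$manifest" >/dev/null ||
    { echo "incomplete manifest: $manifest" >&2; return 1; }
}
```

The optional second argument covers skill directories with a different name, for example
`check_layout enterprise-search enterprise-search`.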

### SKILL.md guidelines

- Describe how Claude should authenticate and call the API. Reference credentials as
  environment variables; never hardcode them.
- Do not include specific performance numbers or benchmark claims without a citation.
- Keep prose qualitative; let the API reference docs carry the detail.
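
A rough `grep` can catch the most obvious violation of the credentials rule. This sketch
assumes the service uses `Authorization: Bearer` headers; `find_literal_tokens` and
`EXAMPLE_API_TOKEN` are hypothetical names. It is a heuristic, so it will miss other
authentication schemes.

```sh
# Hypothetical helper: print lines where a bearer token is written as a literal value.
#   ignored: Authorization: Bearer $EXAMPLE_API_TOKEN   (variable reference)
#   ignored: Authorization: Bearer <token>              (placeholder)
#   flagged: Authorization: Bearer abc123               (literal)
find_literal_tokens() {
  # Returns 0 when a match is found, following grep's exit status.
  grep -rnE 'Authorization: *Bearer +[^$< ]' "$1"
}
```

Point it at your plugin directory; no output means it found nothing to flag.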

### Scripts

- Must be POSIX `sh` or `bash` with no dependencies beyond `curl` and `jq`.
- Must be executable (`chmod +x`).
- Must exit `0` on success and `1` on any request or API error, writing the error message
  to stderr.
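
A minimal sketch of a script body that follows these rules. The `EXAMPLE_*` variables, the
`/search` endpoint, the `q` parameter, bearer authentication, and the `.results` field are
all assumptions for illustration; substitute whatever the real service uses.

```sh
#!/bin/sh
# Hypothetical service: variable names, endpoint, and response shape are assumptions.
example_search() {
  [ "$#" -eq 1 ] || { echo "usage: example_search <query>" >&2; return 1; }
  if [ -z "${EXAMPLE_BASE_URL:-}" ] || [ -z "${EXAMPLE_API_TOKEN:-}" ]; then
    echo "error: set EXAMPLE_BASE_URL and EXAMPLE_API_TOKEN" >&2
    return 1
  fi

  # -f fails on HTTP 400 and above, -sS hides progress but keeps errors,
  # -G sends the URL-encoded data as a GET query string.
  body=$(curl -fsS -G "$EXAMPLE_BASE_URL/search" \
    -H "Authorization: Bearer $EXAMPLE_API_TOKEN" \
    --data-urlencode "q=$1") || { echo "error: request failed" >&2; return 1; }

  # -e makes jq fail when .results is null or absent; invalid JSON also fails.
  results=$(printf '%s\n' "$body" | jq -e '.results') ||
    { echo "error: unexpected API response" >&2; return 1; }
  printf '%s\n' "$results"
}
```

End the file with `example_search "$@"` so the function's return value becomes the script's
exit status. Each failure is mapped to `1` explicitly because `curl` and `jq` use their own
non-zero codes (for example, `curl -f` exits `22` on an HTTP error).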

### Reference docs

- Must be original summaries of the vendor API, not verbatim copies of vendor documentation.
  Vendor docs (Atlassian, Salesforce, Snowflake, etc.) carry restrictive terms; even
  extensive paraphrasing can be a problem. Summarize the shape of the API in your own words.

## Adding a new plugin

1. Copy an existing plugin directory as a starting point.
2. Update `.claude-plugin/plugin.json` with the new service's name, description, and version.
3. Write `SKILL.md`: connection guide, core operations, pagination, and error handling.
4. Add reference docs under `references/` as needed.
5. Add executable scripts under `scripts/` if they make the skill more useful.
6. Add a row to the plugins table in the root `README.md`.
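
Steps 1 and 2 can be scripted. This is a minimal sketch, assuming you run it from the repo
root, the source plugin uses the `<service>-api` directory name, the manifest `name` matches
the directory, and `0.1.0` is an acceptable starting version. `new_plugin` is a hypothetical
helper, not part of the repo.

```sh
# Hypothetical helper. Usage: new_plugin <existing-service> <new-service> <description>
new_plugin() {
  src=$1
  dst=$2
  desc=$3
  [ ! -e "$dst" ] || { echo "error: $dst already exists" >&2; return 1; }

  # Step 1: copy the plugin and rename its skill directory.
  cp -R "$src" "$dst" || return 1
  mv "$dst/skills/$src-api" "$dst/skills/$dst-api" || return 1

  # Step 2: rewrite the three manifest fields, keeping any other keys.
  # Assumption: 0.1.0 is the starting version.
  manifest="$dst/.claude-plugin/plugin.json"
  jq --arg name "$dst" --arg desc "$desc" \
    '.name = $name | .description = $desc | .version = "0.1.0"' \
    "$manifest" > "$manifest.tmp" && mv "$manifest.tmp" "$manifest"
}
```

The temporary file is needed because redirecting `jq` onto its own input would truncate it.
The copied `SKILL.md`, `references/`, and `scripts/` still describe the old service, so
rewrite or delete them in steps 3 to 5.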

## Modifying an existing plugin

- For API endpoint changes, update both `SKILL.md` (if the operation is documented there)
  and the relevant `references/*.md` file.
- For script changes, test against the real service before opening a PR.
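
Before spending real API calls, an offline pass can catch syntax errors and missing execute
bits. This is a minimal sketch, assuming scripts end in `.sh` and `bash` is available;
`check_scripts` is a hypothetical helper and does not replace testing against the service.

```sh
# Hypothetical helper. Usage: check_scripts <service>
check_scripts() {
  rc=0
  # Assumption: scripts use the .sh extension.
  for script in "$1"/skills/*/scripts/*.sh; do
    [ -f "$script" ] || continue   # the glob stays literal when nothing matches
    [ -x "$script" ] || { echo "not executable: $script" >&2; rc=1; }
    bash -n "$script" || rc=1      # -n parses the file without running it
  done
  return "$rc"
}
```

For example, run `check_scripts enterprise-search` from the repo root.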

## Pull request process

1. Fork the repo and create a branch from `main`.
2. Make your changes following the guidelines above.
3. Open a pull request against `main` with a clear description of what changed and why.
4. Sign the CLA when the bot prompts you (first-time contributors only).
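
The Git side of these steps can be sketched as below, assuming `origin` points at your fork
and your uncommitted edits are in a checkout of an up-to-date `main`. `publish_branch` and
the names in the usage line are hypothetical.

```sh
# Hypothetical helper. Usage: publish_branch <branch> <message> <path>...
publish_branch() {
  branch=$1
  message=$2
  shift 2
  git checkout -b "$branch" main &&   # branch from main, carrying local edits along
    git add -- "$@" &&                # stage only the listed paths
    git commit -m "$message" &&
    git push -u origin "$branch"      # assumption: origin is your fork
}
```

For example: `publish_branch add-example "Add example plugin" example README.md`. Staging
explicit paths rather than the whole tree helps keep stray files, such as local notes
containing tokens, out of the pull request.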

## Code of Conduct

This project follows the [Contributor Covenant Code of Conduct](./CODE_OF_CONDUCT.md).
Enforcement contact: opensource@anthropic.com.

## Reporting security issues

See [SECURITY.md](./SECURITY.md).
