# claude-tag-plugins

Plugins for [@claude](https://claude.ai) that connect the agent to common SaaS services.
Each service is its own plugin, so a workspace can connect exactly the services it uses.

## Plugins

| Plugin | What it covers |
|--------|----------------|
| **[asana](./asana)** | Tasks, projects, sections, comments; list, search, create/update |
| **[bigquery](./bigquery)** | Run SQL, list datasets/tables, fetch schemas, manage jobs |
| **[claude-tag-data-viz](./claude-tag-data-viz)** | Compose polished charts from tabular data as PNG, SVG, or self-contained interactive HTML |
| **[claude-tag-oncall](./claude-tag-oncall)** | On-call support for @Claude in Slack: alert triage, incident investigation, situation reports (sitreps), postmortems, rotation handoff |
| **[claude-tag-troubleshoot](./claude-tag-troubleshoot)** | Configure and debug @Claude agents: agent scopes, profiles, connections, plugin/skill loading |
| **[confluence](./confluence)** | Search pages, read/create/update content, spaces, comments |
| **[datadog](./datadog)** | Logs, metrics, monitors, dashboards, SLOs, events, traces, incidents |
| **[enterprise-search](./enterprise-search)** | Search across all connected sources, read documents, submit relevance feedback |
| **[google-drive](./google-drive)** | Search, read, upload, share files; folders; Docs/Sheets export |
| **[grafana](./grafana)** | Dashboards, datasource queries, alerting, annotations, folders |
| **[hubspot](./hubspot)** | Contacts, companies, deals, tickets; CRM search; associations |
| **[jira](./jira)** | Search with JQL, create/transition issues, comments, sprints |
| **[linear](./linear)** | Issues, projects, cycles, teams |
| **[notion](./notion)** | Search, pages, databases, blocks, block children |
| **[pagerduty](./pagerduty)** | Incidents, who's on-call, schedules, escalation policies, services |
| **[redshift](./redshift)** | Run SQL, poll results, list schemas/tables |
| **[salesforce](./salesforce)** | Query records, CRUD objects, describe schema, composite requests |
| **[sentry](./sentry)** | Issues, events, projects, releases, stats |
| **[snowflake](./snowflake)** | Run SQL statements, poll/fetch results, warehouses |

## Getting Started

### Claude Tag

```bash
# Add the marketplace first
claude plugin marketplace add anthropics/claude-tag-plugins

# Install the services you use
claude plugin install jira@claude-tag-plugins
claude plugin install datadog@claude-tag-plugins
```
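
To set up several services at once, a minimal sketch is to generate one install command per
plugin name. The `install_cmds` helper is hypothetical (it is not part of this repo or the
`claude` CLI) and assumes each name matches an entry in the plugin table.

```bash
# Hypothetical helper: print one install command per plugin name.
# It only prints the commands, so nothing is installed yet.
install_cmds() {
  for plugin in "$@"; do
    printf 'claude plugin install %s@claude-tag-plugins\n' "$plugin"
  done
}

install_cmds jira datadog sentry
```

After reviewing the output, run it with `install_cmds jira datadog sentry | sh`.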

Once a plugin is installed, its skills activate automatically when they are relevant to the task.

## How It Works

Each service plugin follows the same structure:

```
<service>/
├── .claude-plugin/plugin.json   # Manifest
└── skills/<service>-api/
    ├── SKILL.md                 # How to connect and core operations
    ├── references/              # Full endpoint catalog, read on demand
    └── scripts/                 # Executable helpers (where present)
```

The [`claude-tag-data-viz`](./claude-tag-data-viz) and
[`claude-tag-troubleshoot`](./claude-tag-troubleshoot) helper plugins use the same
`skills/<name>/` layout but carry different content: `claude-tag-data-viz` ships a Python
charting kit instead of curl scripts, and `claude-tag-troubleshoot` ships a slash command
plus two documentation-only skills.
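
As a minimal sketch of the service plugin layout in practice, the function below checks that a
directory contains the expected pieces. `check_plugin` is a hypothetical helper, and it assumes
the skill directory is named exactly `<service>-api` after the plugin directory.

```bash
# Hypothetical helper: report missing parts of a service plugin.
# Returns 0 if the layout matches, 1 otherwise.
check_plugin() {
  dir=${1%/}
  # Assumption: the skill directory is "<plugin directory name>-api".
  skill="$dir/skills/$(basename "$dir")-api"
  rc=0
  for f in "$dir/.claude-plugin/plugin.json" "$skill/SKILL.md"; do
    [ -f "$f" ] || { echo "missing: $f"; rc=1; }
  done
  [ -d "$skill/references" ] || { echo "missing: $skill/references"; rc=1; }
  # scripts/ is optional, so it is not checked.
  return "$rc"
}

# Build a throwaway plugin skeleton and check it.
demo=$(mktemp -d)
mkdir -p "$demo/jira/.claude-plugin" "$demo/jira/skills/jira-api/references"
touch "$demo/jira/.claude-plugin/plugin.json" "$demo/jira/skills/jira-api/SKILL.md"
check_plugin "$demo/jira" && echo "layout ok"   # prints "layout ok"
rm -rf "$demo"
```

The check targets service plugins only, since the `-api` suffix is part of their naming pattern.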

## Authentication

Plugins contain **no auth setup instructions** because the runtime handles authentication.
The runtime injects credentials into outbound requests; the environment variables each plugin
references (`$DD_API_KEY`, `$ATLASSIAN_API_TOKEN`, `$BQ_TOKEN`, ...) exist only to keep requests
well-formed and may hold placeholder values.
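
A minimal sketch of what "well-formed" means here: the request still carries a syntactically
valid auth header even when no real token is set. The `auth_header` helper, the literal value
`placeholder`, and `PROJECT_ID` are assumptions for illustration, not what the bundled scripts
necessarily use.

```bash
# Hypothetical helper: always emit a well-formed header.
# Assumption: "placeholder" stands in when BQ_TOKEN is unset or empty,
# and the runtime supplies the real credential on the outbound request.
auth_header() {
  printf 'Authorization: Bearer %s\n' "${BQ_TOKEN:-placeholder}"
}

# Example request (PROJECT_ID is a hypothetical variable):
# curl -H "$(auth_header)" \
#   "https://bigquery.googleapis.com/bigquery/v2/projects/${PROJECT_ID}/datasets"
```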

## Security Considerations

The bundled scripts use `Authorization: Bearer ${TOKEN}` headers. When the scripts run
**outside** the credential-injecting runtime (e.g. local development or CI without secrets
configured), the token variable is unset or holds a placeholder, so requests are rejected
with `401`. Never commit real credentials; configure them through your runtime's secret
injection mechanism. To report a security vulnerability, see [SECURITY.md](./SECURITY.md).
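
For local or CI runs, one option is to fail early instead of waiting for the `401`. This is a
minimal sketch: `require_real_token` is a hypothetical helper, and it assumes the placeholder
value is the literal string `placeholder`.

```bash
# Hypothetical preflight check for runs outside the runtime.
# Assumption: the placeholder value is the literal string "placeholder".
# The token itself is never printed, so it cannot leak into CI logs.
require_real_token() {
  case "${TOKEN:-}" in
    ""|placeholder)
      echo "TOKEN is unset or a placeholder; requests would get 401" >&2
      return 1
      ;;
  esac
}

if require_real_token; then
  echo "token present, sending request"
else
  echo "skipping request"
fi
```

Skip this check inside the runtime, where a placeholder value is expected.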

## Maintenance Status

Active — maintained by Anthropic. Bug reports and PRs are welcome; see
[CONTRIBUTING.md](./CONTRIBUTING.md).

## Contributing

See [CONTRIBUTING.md](./CONTRIBUTING.md).

## License

Apache License 2.0 — see [LICENSE](./LICENSE).

The `claude-tag-data-viz` plugin bundles third-party JavaScript libraries (React, ReactDOM, react-is, Recharts) under their original MIT licenses. See [NOTICE](./NOTICE) for full attribution and license text.
