# Security Policy

Thank you for helping us keep claude-tag-plugins and the systems they interact with secure.

## Reporting Security Issues

This repository is maintained by [Anthropic](https://www.anthropic.com/).

The security of our systems and user data is Anthropic's top priority. We appreciate the work
of security researchers who act in good faith to identify and report potential
vulnerabilities.

Our security program is managed on HackerOne, and we ask that you report any validated
vulnerability in this repository through the HackerOne
[submission form](https://hackerone.com/4f1f16ba-10d3-4d09-9ecc-c721aad90f24/embedded_submissions/new).

## Anthropic Bug Bounty

Our Bug Bounty Program Guidelines are defined on our
[HackerOne program page](https://hackerone.com/anthropic).
